# PR Review Toolkit

A collection of specialized agents for pull request review, covering code comments, test coverage, error handling, type design, code quality, and code simplification.

## Overview

This plugin bundles six review agents, each focused on one aspect of code quality. Use them individually for targeted reviews or together for a full PR analysis.

## Agents

### 1. comment-analyzer
**Focus**: Code comment accuracy and maintainability

**Analyzes:**
- Comment accuracy vs actual code
- Documentation completeness
- Comment rot and technical debt
- Misleading or outdated comments

**When to use:**
- After adding documentation
- Before finalizing PRs with comment changes
- When reviewing existing comments

**Triggers:**
```
"Check if the comments are accurate"
"Review the documentation I added"
"Analyze comments for technical debt"
```
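
As a small illustration of comment rot, the sketch below shows the kind of mismatch between a comment and its code that this agent targets. The function name and the threshold of 100 are hypothetical, and the agent's actual findings may be worded differently.

```python
# Hypothetical example: the function name and threshold are made up.
def discount_applies_stale(order_total: float) -> bool:
    # True for orders over 100.  <- misleading: exactly 100 also qualifies
    return order_total >= 100


def discount_applies(order_total: float) -> bool:
    # True for orders of 100 or more.
    return order_total >= 100
```

The two functions behave identically; only the second comment describes the boundary correctly.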

### 2. pr-test-analyzer
**Focus**: Test coverage quality and completeness

**Analyzes:**
- Behavioral vs line coverage
- Critical gaps in test coverage
- Test quality and resilience
- Edge cases and error conditions

**When to use:**
- After creating a PR
- When adding new functionality
- To verify test thoroughness

**Triggers:**
```
"Check if the tests are thorough"
"Review test coverage for this PR"
"Are there any critical test gaps?"
```
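
The difference between line coverage and behavioral coverage can be sketched with a hypothetical `clamp` function (not part of this plugin). Both tests execute every line of `clamp`, but only one checks what it is supposed to do.

```python
# Hypothetical function under test.
def clamp(value: int, low: int, high: int) -> int:
    return max(low, min(value, high))


def test_line_coverage_only() -> None:
    # Covers every line, yet would still pass if clamp returned value unchanged.
    assert clamp(5, 0, 10) == 5


def test_behavior() -> None:
    # Exercises both bounds and a boundary value.
    assert clamp(-3, 0, 10) == 0
    assert clamp(42, 0, 10) == 10
    assert clamp(10, 0, 10) == 10
```

A suite containing only the first test is the sort of gap a behavioral review is meant to surface.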

### 3. silent-failure-hunter
**Focus**: Error handling and silent failures

**Analyzes:**
- Silent failures in catch blocks
- Inadequate error handling
- Inappropriate fallback behavior
- Missing error logging

**When to use:**
- After implementing error handling
- When reviewing try/catch blocks
- Before finalizing PRs with error handling

**Triggers:**
```
"Review the error handling"
"Check for silent failures"
"Analyze catch blocks in this PR"
```
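
A minimal sketch of a silent failure and one possible fix, using Python's `try`/`except` as the equivalent of a try/catch block. The config-loading functions are hypothetical, and logging then re-raising is only one reasonable remedy.

```python
import json
import logging

logger = logging.getLogger(__name__)


# Hypothetical example of a silent failure.
def load_config_silent(text: str) -> dict:
    try:
        return json.loads(text)
    except Exception:
        # Broad catch, no logging, and a fallback that hides the error.
        return {}


# Hypothetical fix: catch the specific error, log it, and let it propagate.
def load_config(text: str) -> dict:
    try:
        return json.loads(text)
    except json.JSONDecodeError:
        logger.exception("Config is not valid JSON")
        raise
```

With the first version, callers cannot tell a broken config from an empty one.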

### 4. type-design-analyzer
**Focus**: Type design quality and invariants

**Analyzes:**
- Type encapsulation (rated 1-10)
- Invariant expression (rated 1-10)
- Type usefulness (rated 1-10)
- Invariant enforcement (rated 1-10)

**When to use:**
- When introducing new types
- When creating a PR that includes data models
- When refactoring type designs

**Triggers:**
```
"Review the UserAccount type design"
"Analyze type design in this PR"
"Check if this type has strong invariants"
```
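
To make "invariant enforcement" concrete, here is one way a `UserAccount` type might enforce its own rules. The fields, the rules, and the `withdraw` method are assumptions made for illustration.

```python
from dataclasses import dataclass, replace


# Hypothetical type: fields and invariants are illustrative assumptions.
@dataclass(frozen=True)  # frozen blocks ordinary attribute reassignment
class UserAccount:
    username: str
    balance_cents: int

    def __post_init__(self) -> None:
        # Invariants are checked every time an instance is constructed.
        if not self.username:
            raise ValueError("username must not be empty")
        if self.balance_cents < 0:
            raise ValueError("balance must not be negative")

    def withdraw(self, amount_cents: int) -> "UserAccount":
        if amount_cents <= 0:
            raise ValueError("amount must be positive")
        # replace() builds a new instance, so __post_init__ rejects overdrafts.
        return replace(self, balance_cents=self.balance_cents - amount_cents)
```

Because the checks live in the type, callers do not need to repeat them at every use site.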

### 5. code-reviewer
**Focus**: General code review against project guidelines

**Analyzes:**
- CLAUDE.md compliance
- Style violations
- Potential bugs
- Code quality issues

**When to use:**
- After writing or modifying code
- Before committing changes
- Before creating pull requests

**Triggers:**
```
"Review my recent changes"
"Check if everything looks good"
"Review this code before I commit"
```
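
As an example of a bug that reads fine at a glance, the sketch below shows a mutable default argument and a common fix. The function names are hypothetical, and whether a given review flags this will depend on the code and project guidelines.

```python
from typing import List, Optional


# Hypothetical bug: the default list is created once and shared across calls.
def add_tag_buggy(tag: str, tags: List[str] = []) -> List[str]:
    tags.append(tag)
    return tags


# Hypothetical fix: create a fresh list whenever none is supplied.
def add_tag(tag: str, tags: Optional[List[str]] = None) -> List[str]:
    if tags is None:
        tags = []
    tags.append(tag)
    return tags
```

Calling `add_tag_buggy` twice without `tags` accumulates both values in the same list, while `add_tag` starts fresh each time.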

### 6. code-simplifier
**Focus**: Code simplification and refactoring

**Analyzes:**
- Code clarity and readability
- Unnecessary complexity and nesting
- Redundant code and abstractions
- Consistency with project standards
- Overly compact or clever code

**When to use:**
- After writing or modifying code
- After passing code review
- When code works but feels complex

**Triggers:**
```
"Simplify this code"
"Make this clearer"
"Refine this implementation"
```

**Note**: This agent preserves functionality while improving code structure and maintainability.
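
A sketch of a behavior-preserving simplification, assuming a hypothetical shipping rule (free for members or for orders of 50 or more, otherwise 5). The agent's actual suggestions may differ.

```python
# Hypothetical "before": correct, but nested three levels deep.
def shipping_cost_nested(total: int, is_member: bool) -> int:
    if total > 0:
        if is_member:
            cost = 0
        else:
            if total >= 50:
                cost = 0
            else:
                cost = 5
    else:
        raise ValueError("total must be positive")
    return cost


# Hypothetical "after": a guard clause and one combined condition.
def shipping_cost(total: int, is_member: bool) -> int:
    if total <= 0:
        raise ValueError("total must be positive")
    if is_member or total >= 50:
        return 0
    return 5
```

Running both versions over the same inputs is a quick way to confirm that a simplification did not change behavior.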

## Usage Patterns

### Individual Agent Usage

Ask a question that matches an agent's focus area, and Claude will normally trigger that agent automatically:

```
"Can you check if the tests cover all edge cases?"
→ Triggers pr-test-analyzer

"Review the error handling in the API client"
→ Triggers silent-failure-hunter

"I've added documentation - is it accurate?"
→ Triggers comment-analyzer
```

### Comprehensive PR Review

For a thorough PR review, list every aspect you want checked in one request:

```
"I'm ready to create this PR. Please:
1. Review test coverage
2. Check for silent failures
3. Verify code comments are accurate
4. Review any new types
5. General code review"
```

Each item matches one agent's focus area, so this request triggers the relevant agents, each analyzing a different aspect of your PR.

### Proactive Review

Claude may proactively use these agents based on context:

- **After writing code** → code-reviewer
- **After adding docs** → comment-analyzer
- **Before creating a PR** → multiple agents, depending on what changed
- **After adding types** → type-design-analyzer

## Installation

Install from your personal marketplace. Enter the slash command in a Claude session, not in a shell:

```
/plugins
# Find "pr-review-toolkit"
# Install
```

Alternatively, add the plugin to your settings manually.

## Agent Details

### Confidence Scoring

Agents provide confidence scores for their findings:

**comment-analyzer**: Identifies issues with high confidence in accuracy checks

**pr-test-analyzer**: Rates test gaps 1-10 (10 = critical, must add)

**silent-failure-hunter**: Flags error handling issues with a severity

**type-design-analyzer**: Rates four dimensions (encapsulation, invariant expression, usefulness, invariant enforcement) on a 1-10 scale

**code-reviewer**: Scores issues 0-100 (91-100 = critical)

**code-simplifier**: Identifies complexity and suggests simplifications

### Output Formats

All agents provide structured, actionable output:
- A clear statement of each issue
- Specific file and line references
- An explanation of why the issue is a problem
- Suggestions for improvement
- Findings ordered by severity
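
If you track findings yourself, these elements could be modeled roughly as below. This is not the agents' output schema: the `Finding` class, its field names, and the sample values are hypothetical. Only the code-reviewer scale (0-100, with 91-100 critical) comes from this README.

```python
from dataclasses import dataclass
from typing import List

CRITICAL_THRESHOLD = 91  # code-reviewer treats 91-100 as critical


# Hypothetical record; not an output format defined by the plugin.
@dataclass
class Finding:
    issue: str
    file: str
    line: int
    why: str
    suggestion: str
    score: int  # 0-100 on the code-reviewer scale

    @property
    def critical(self) -> bool:
        return self.score >= CRITICAL_THRESHOLD


def prioritize(findings: List[Finding]) -> List[Finding]:
    # Highest score first, so critical issues are addressed before minor ones.
    return sorted(findings, key=lambda f: f.score, reverse=True)


# Made-up sample data.
findings = [
    Finding("Unused import", "app.py", 3, "Adds noise", "Remove it", 30),
    Finding("Unchecked None", "api.py", 42, "Can crash", "Add a guard", 95),
]
ordered = prioritize(findings)
```

Scores from different agents use different scales, so compare them only within one agent's results.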

## Best Practices

### When to Use Each Agent

**Before Committing:**
- code-reviewer (general quality)
- silent-failure-hunter (if error handling changed)

**Before Creating a PR:**
- pr-test-analyzer (test coverage check)
- comment-analyzer (if comments were added or modified)
- type-design-analyzer (if types were added or modified)
- code-reviewer (final sweep)

**After Passing Review:**
- code-simplifier (improve clarity and maintainability)

**During PR Review:**
- Any agent for specific concerns raised
- Targeted re-review after fixes
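
The commit, PR, and post-review checklists above can be sketched as a small lookup. The `agents_for` helper and the stage and change labels are hypothetical; Claude does not use this function to pick agents.

```python
from typing import List, Set


# Hypothetical helper: stage and change labels are illustrative assumptions.
def agents_for(stage: str, changed: Set[str]) -> List[str]:
    if stage == "before_commit":
        agents = ["code-reviewer"]
        if "error_handling" in changed:
            agents.append("silent-failure-hunter")
        return agents
    if stage == "before_pr":
        agents = ["pr-test-analyzer"]
        if "comments" in changed:
            agents.append("comment-analyzer")
        if "types" in changed:
            agents.append("type-design-analyzer")
        agents.append("code-reviewer")  # final sweep
        return agents
    if stage == "after_review":
        return ["code-simplifier"]
    raise ValueError(f"unknown stage: {stage}")
```

For example, `agents_for("before_pr", {"types"})` returns `pr-test-analyzer`, `type-design-analyzer`, and `code-reviewer`, in that order.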

### Running Multiple Agents

You can ask Claude to run multiple agents in parallel or sequentially:

**Parallel** (faster):
```
"Run pr-test-analyzer and comment-analyzer in parallel"
```

**Sequential** (when one informs the other):
```
"First review test coverage, then check code quality"
```
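
The choice comes down to whether one review needs another's result. The sketch below models that dependency with a hypothetical `run_agent` stub; it is an analogy, not how Claude schedules agents.

```python
from concurrent.futures import ThreadPoolExecutor


# Hypothetical stub standing in for an agent run.
def run_agent(name: str, context: str = "") -> str:
    suffix = f" (informed by: {context})" if context else ""
    return f"{name} report{suffix}"


# Parallel: the two reviews are independent, so neither waits on the other.
with ThreadPoolExecutor() as pool:
    parallel_reports = list(
        pool.map(run_agent, ["pr-test-analyzer", "comment-analyzer"])
    )

# Sequential: the second review takes the first report as input.
coverage_report = run_agent("pr-test-analyzer")
quality_report = run_agent("code-reviewer", context=coverage_report)
```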

## Tips

- **Be specific**: Target specific agents for focused review
- **Use proactively**: Run before creating PRs, not after
- **Address critical issues first**: Agents prioritize findings
- **Iterate**: Run again after fixes to verify
- **Don't over-use**: Focus on changed code, not entire codebase

## Troubleshooting

### Agent Not Triggering

**Issue**: You asked for a review, but the agent didn't run

**Solution**:
- Be more specific in your request
- Mention the agent by name (e.g., "pr-test-analyzer")
- Reference the specific concern (e.g., "test coverage")

### Agent Analyzing the Wrong Files

**Issue**: The agent reviews too many files or the wrong ones

**Solution**:
- Specify which files to focus on
- Reference the PR number or branch
- Mention "recent changes" or "git diff"
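
One way to scope a request is to list the changed files with `git diff --name-only` and paste them into the prompt. A minimal sketch, assuming a base branch named `main`; the helper names and the prompt wording are hypothetical.

```python
import subprocess
from typing import List


# Hypothetical helper; assumes the base branch is named "main".
def changed_files(base: str = "main") -> List[str]:
    # base...HEAD compares HEAD against its merge base with the base branch.
    result = subprocess.run(
        ["git", "diff", "--name-only", f"{base}...HEAD"],
        capture_output=True,
        text=True,
        check=True,
    )
    return result.stdout.splitlines()


# Hypothetical helper; the prompt wording is only an example.
def scoped_prompt(agent: str, files: List[str]) -> str:
    return f"Run {agent} on these files only: {', '.join(files)}"
```

Inside a repository, `print(scoped_prompt("code-reviewer", changed_files()))` prints a request that names both the agent and the files.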

## Integration with Workflow

This plugin pairs well with:
- **build-validator**: Run the build and tests before review
- **Project-specific agents**: Combine with your custom agents

**Recommended workflow:**
1. Write code → **code-reviewer**
2. Fix issues → **silent-failure-hunter** (if error handling changed)
3. Add tests → **pr-test-analyzer**
4. Document → **comment-analyzer**
5. Review passes → **code-simplifier** (polish)
6. Create PR

## Contributing

Found issues or have suggestions? These agents are maintained in:
- User agents: `~/.claude/agents/`
- Project agents: `.claude/agents/` in claude-cli-internal

## License

MIT

## Author

Daisy (daisy@anthropic.com)

---

**Quick Start**: Ask for a review and the matching agent should trigger automatically. If it doesn't, mention the agent by name.
