---
description: "Comprehensive PR review using specialized agents"
argument-hint: "[review-aspects]"
allowed-tools: ["Bash", "Glob", "Grep", "Read", "Task"]
---

# Comprehensive PR Review

Run a comprehensive pull request review using multiple specialized agents, each focusing on a different aspect of code quality.

**Review Aspects (optional):** "$ARGUMENTS"

## Review Workflow:

1. **Determine Review Scope**
   - Run `git status` to identify changed files
   - Parse the arguments to see whether the user requested specific review aspects
   - Default: run all applicable reviews

2. **Available Review Aspects:**

   - **comments** - Analyze code comment accuracy and maintainability
   - **tests** - Review test coverage quality and completeness
   - **errors** - Check error handling for silent failures
   - **types** - Analyze type design and invariants (if types were added or modified)
   - **code** - Review code quality and compliance with project guidelines
   - **simplify** - Simplify code for clarity and maintainability
   - **all** - Run all applicable reviews (default)

3. **Identify Changed Files**
   - Run `git diff --name-only` to see modified files
   - Check if PR already exists: `gh pr view`
   - Identify file types and what reviews apply

4. **Determine Applicable Reviews**

   Select agents based on the changes:
   - **Always applicable**: code-reviewer (general quality)
   - **If test files changed**: pr-test-analyzer
   - **If comments or docs were added**: comment-analyzer
   - **If error handling changed**: silent-failure-hunter
   - **If types were added or modified**: type-design-analyzer
   - **After the other reviews pass**: code-simplifier (polish and refine)

5. **Launch Review Agents**

   **Sequential approach** (default, one agent at a time):
   - Easier to understand and act on
   - Each report is complete before the next agent starts
   - Good for interactive review

   **Parallel approach** (user requests it with the `parallel` argument):
   - Launches all agents simultaneously
   - Faster for a comprehensive review
   - Results come back together

6. **Aggregate Results**

   After all agents complete, group their findings into:
   - **Critical Issues** (must fix before merge)
   - **Important Issues** (should fix)
   - **Suggestions** (nice to have)
   - **Strengths** (what the PR does well)

7. **Provide Action Plan**

   Present the findings using this template:
   ```markdown
   # PR Review Summary

   ## Critical Issues (X found)
   - [agent-name]: Issue description [file:line]

   ## Important Issues (X found)
   - [agent-name]: Issue description [file:line]

   ## Suggestions (X found)
   - [agent-name]: Suggestion [file:line]

   ## Strengths
   - What's well-done in this PR

   ## Recommended Action
   1. Fix critical issues first
   2. Address important issues
   3. Consider suggestions
   4. Re-run review after fixes
   ```
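
Steps 6 and 7 amount to grouping findings by severity and filling in the template. A minimal sketch, assuming each agent's report can be reduced to simple records; `Finding`, `render_summary`, and the severity labels are hypothetical names, not part of the plugin:

```python
from typing import NamedTuple


class Finding(NamedTuple):
    # Hypothetical record shape; real agent reports may be structured differently.
    agent: str
    severity: str  # assumed labels: "critical", "important", "suggestion"
    description: str
    location: str  # "file:line"


SECTIONS = [
    ("critical", "Critical Issues"),
    ("important", "Important Issues"),
    ("suggestion", "Suggestions"),
]
ACTIONS = [
    "Fix critical issues first",
    "Address important issues",
    "Consider suggestions",
    "Re-run review after fixes",
]


def render_summary(findings: list[Finding], strengths: list[str]) -> str:
    """Render findings in the template's section order."""
    lines = ["# PR Review Summary"]
    for severity, title in SECTIONS:
        group = [f for f in findings if f.severity == severity]
        lines += ["", f"## {title} ({len(group)} found)"]
        lines += [f"- [{f.agent}]: {f.description} [{f.location}]" for f in group]
    lines += ["", "## Strengths"] + [f"- {s}" for s in strengths]
    lines += ["", "## Recommended Action"]
    lines += [f"{i}. {action}" for i, action in enumerate(ACTIONS, start=1)]
    return "\n".join(lines)
```

Empty sections still print with a count of zero, so the reader can tell that a category was checked and came back clean.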

## Usage Examples:

**Full review (default):**
```
/pr-review-toolkit:review-pr
```

**Specific aspects:**
```
/pr-review-toolkit:review-pr tests errors
# Reviews only test coverage and error handling

/pr-review-toolkit:review-pr comments
# Reviews only code comments

/pr-review-toolkit:review-pr simplify
# Simplifies code after passing review
```
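
One way to read these invocations is as a mapping from aspect names to agents. A rough sketch, assuming the pairing inferred from the aspect and agent names in this document; `parse_arguments` is a hypothetical helper:

```python
# Assumed pairing, inferred from the aspect and agent names.
ASPECT_AGENTS = {
    "comments": "comment-analyzer",
    "tests": "pr-test-analyzer",
    "errors": "silent-failure-hunter",
    "types": "type-design-analyzer",
    "code": "code-reviewer",
    "simplify": "code-simplifier",
}


def parse_arguments(arguments: str) -> tuple[list[str], bool]:
    """Hypothetical helper: return (candidate agents, run in parallel)."""
    words = arguments.split()
    parallel = "parallel" in words
    aspects = [w for w in words if w != "parallel"]

    # No aspects, or "all", makes every agent a candidate.
    if not aspects or "all" in aspects:
        aspects = list(ASPECT_AGENTS)

    # dict.fromkeys drops duplicates while keeping the user's order.
    return [ASPECT_AGENTS[a] for a in dict.fromkeys(aspects)], parallel
```

For `all`, the result is only a candidate list; step 4 of the workflow still narrows it to the reviews that apply to the changes.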

**Parallel review:**
```
/pr-review-toolkit:review-pr all parallel
# Launches all agents in parallel
```
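
The difference between sequential and parallel launch can be illustrated with a thread pool. This is an analogy only: the thread pool is a stand-in for however the agents are really dispatched, and `run_agent` and `launch` are hypothetical names:

```python
from concurrent.futures import ThreadPoolExecutor


def run_agent(name: str) -> str:
    # Hypothetical stand-in for launching one review agent and awaiting its report.
    return f"report from {name}"


def launch(agents: list[str], parallel: bool = False) -> dict[str, str]:
    """Run each agent and return its report keyed by agent name."""
    if not parallel or not agents:
        # Sequential: each report is complete before the next agent starts.
        return {name: run_agent(name) for name in agents}

    # Parallel: submit every agent at once; map yields results in input order.
    with ThreadPoolExecutor(max_workers=len(agents)) as pool:
        return dict(zip(agents, pool.map(run_agent, agents)))
```

Both modes return the same structure, so aggregating the results does not depend on how the agents were launched.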

## Agent Descriptions:

**comment-analyzer**:
- Verifies that comments match the code they describe
- Identifies comment rot (comments left stale by later code changes)
- Checks documentation completeness

**pr-test-analyzer**:
- Reviews behavioral test coverage
- Identifies critical coverage gaps
- Evaluates test quality

**silent-failure-hunter**:
- Finds silent failures (errors that are swallowed without being reported)
- Reviews catch blocks
- Checks error logging

**type-design-analyzer**:
- Analyzes type encapsulation
- Reviews how well types express their invariants
- Rates type design quality

**code-reviewer**:
- Checks CLAUDE.md compliance
- Detects bugs
- Reviews general code quality

**code-simplifier**:
- Simplifies complex code
- Improves clarity and readability
- Applies project standards
- Preserves functionality
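
Which of these agents apply depends on the diff (workflow step 4). A minimal sketch of that selection, assuming crude keyword and path heuristics; `select_agents` and every pattern in it are illustrative guesses, not rules the plugin defines:

```python
import re

# Assumed heuristics; a real review should judge the diff in context.
TEST_PATH = re.compile(r"(^|/)tests?/|(^|/)test_|[._](test|spec)\.")
ERROR_CODE = re.compile(r"\b(try|catch|except|finally|raise|throw)\b")
TYPE_DECL = re.compile(r"^\s*(export\s+)?(class|interface|type|struct|enum)\s")


def select_agents(paths: list[str], diff: str) -> list[str]:
    """Hypothetical helper: pick agents from changed paths and a unified diff."""
    # Keep added and removed lines, skipping the "+++ " and "--- " file headers.
    edits = [
        line for line in diff.splitlines()
        if line.startswith(("+", "-")) and not line.startswith(("+++ ", "--- "))
    ]
    changed = [line[1:] for line in edits]
    added = [line[1:].lstrip() for line in edits if line.startswith("+")]

    agents = ["code-reviewer"]  # always applicable
    if any(TEST_PATH.search(p) for p in paths):
        agents.append("pr-test-analyzer")
    if any(p.endswith((".md", ".rst")) for p in paths) or any(
        line.startswith(("#", "//", "/*")) for line in added
    ):
        agents.append("comment-analyzer")
    if any(ERROR_CODE.search(line) for line in changed):
        agents.append("silent-failure-hunter")
    if any(TYPE_DECL.search(line) for line in changed):
        agents.append("type-design-analyzer")
    return agents
```

code-simplifier is left out on purpose, since it runs only after the other reviews pass.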

## Tips:

- **Run early**: Review before creating the PR, not after
- **Focus on changes**: Agents analyze the `git diff` output by default
- **Address critical first**: Fix high-priority issues before lower-priority ones
- **Re-run after fixes**: Verify that the issues are resolved
- **Use specific reviews**: Target specific aspects when you know the concern
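
Because the agents work from the diff, the choice of diff matters: plain `git diff --name-only` lists only unstaged changes. A small sketch of choosing the comparison, assuming a repository with at least one commit; `diff_command`, `changed_files`, and the `base` parameter are hypothetical:

```python
import subprocess
from typing import Optional


def diff_command(base: Optional[str] = None) -> list[str]:
    """Hypothetical helper: build the git command that lists files to review."""
    if base is None:
        # Uncommitted work: staged and unstaged changes to tracked files.
        return ["git", "diff", "--name-only", "HEAD"]
    # Committed work: changes on HEAD since it diverged from the base branch.
    return ["git", "diff", "--name-only", f"{base}...HEAD"]


def changed_files(base: Optional[str] = None) -> list[str]:
    """Run the command and return one path per changed file."""
    result = subprocess.run(
        diff_command(base), capture_output=True, text=True, check=True
    )
    return result.stdout.splitlines()
```

Neither form lists untracked files, so new files need to be staged (or spotted in `git status`) to be included.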

## Workflow Integration:

**Before committing:**
```
1. Write code
2. Run: /pr-review-toolkit:review-pr code errors
3. Fix any critical issues
4. Commit
```

**Before creating PR:**
```
1. Stage all changes
2. Run: /pr-review-toolkit:review-pr all
3. Address all critical and important issues
4. Run specific reviews again to verify
5. Commit, push, and create the PR
```
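
The two workflows above set different bars: committing requires no critical issues, while creating a PR also requires no important ones. A minimal sketch of that gate, assuming findings are `(severity, description)` pairs; `blocking_issues` and the stage names are hypothetical:

```python
# Assumed stage names and severity labels, mirroring the two workflows.
BLOCKING = {
    "commit": {"critical"},
    "pr": {"critical", "important"},
}


def blocking_issues(findings: list[tuple[str, str]], stage: str) -> list[str]:
    """Hypothetical helper: descriptions that must be fixed before this stage."""
    return [text for severity, text in findings if severity in BLOCKING[stage]]
```

An empty result means the stage can proceed; suggestions never block either stage.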

**After PR feedback:**
```
1. Make requested changes
2. Run targeted reviews based on feedback
3. Verify issues are resolved
4. Push updates
```
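
Verifying that issues are resolved can be framed as comparing two review runs. A rough sketch, assuming findings are `(agent, description, "file:line")` tuples and that an agent describes the same issue the same way twice, which may not hold in practice; `compare_runs` is a hypothetical helper:

```python
def compare_runs(
    before: list[tuple[str, str, str]], after: list[tuple[str, str, str]]
) -> dict[str, set[tuple[str, str, str]]]:
    """Hypothetical helper: split findings into resolved, remaining, and new."""

    def keys(findings):
        # Drop the line number: fixes often shift code up or down the file.
        return {
            (agent, text, location.rsplit(":", 1)[0])
            for agent, text, location in findings
        }

    old, new = keys(before), keys(after)
    return {"resolved": old - new, "remaining": old & new, "new": new - old}
```

The `new` set is worth checking before pushing, since a fix for one piece of feedback can introduce another issue.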

## Notes:

- Agents run autonomously and return detailed reports
- Each agent analyzes its own specialty in depth
- Results are actionable and include specific `file:line` references
- Each agent uses a model suited to the complexity of its task
- All agents appear in the `/agents` list
